# Using Claude Code in devcontainers

## Requirements

This feature requires Node.js and npm to be available in the container. Choose one of the following:

1. Use a base container image that includes Node.js.
2. Add the Node.js feature to your `devcontainer.json`.
3. Let this feature attempt to install Node.js automatically (best-effort; works on Debian/Ubuntu, Alpine, Fedora, RHEL, and CentOS).

Note: When this feature installs Node.js automatically, it uses a compatible LTS version (Node.js 18.x).
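
As a minimal sketch of the automatic install path, the `devcontainer.json` below lists only the Claude Code feature on an Ubuntu base image. The image name and the `postCreateCommand` check are assumptions for illustration; any image from a supported distribution should work similarly. `devcontainer.json` accepts comments, so the assumptions are also marked inline.

```jsonc
{
    // Assumption: an Ubuntu base image that does not ship Node.js.
    "image": "mcr.microsoft.com/devcontainers/base:ubuntu",
    "features": {
        // No Node.js feature is listed, so this feature attempts the install itself.
        "ghcr.io/anthropics/devcontainer-features/claude-code:1": {}
    },
    // Assumption: optional check that prints the installed versions after creation.
    "postCreateCommand": "node --version && npm --version"
}
```

Because this path is best-effort, printing the versions is a quick way to confirm what ended up in the container.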

## Recommended configuration

For most setups, we recommend explicitly adding both the Node.js feature and the Claude Code feature to your `devcontainer.json`:

```json
{
    "features": {
        "ghcr.io/devcontainers/features/node:1": {},
        "ghcr.io/anthropics/devcontainer-features/claude-code:1": {}
    }
}
```
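
A complete file using both features might look like the following sketch, which also selects a Node.js version through the Node.js feature's `version` option. The base image, the version `20`, and the `claude --version` check are assumptions for illustration, so adjust them to your project.

```jsonc
{
    // Assumption: a Debian base image; substitute your own.
    "image": "mcr.microsoft.com/devcontainers/base:debian",
    "features": {
        "ghcr.io/devcontainers/features/node:1": {
            // Assumption: Node.js 20 is only an example version.
            "version": "20"
        },
        "ghcr.io/anthropics/devcontainer-features/claude-code:1": {}
    },
    // Assumption: the CLI is installed on PATH as `claude`.
    "postCreateCommand": "node --version && claude --version"
}
```

Adding the Node.js feature explicitly lets you choose the Node.js version instead of relying on the best-effort automatic install.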

## Using with containers that already have Node.js

If your container already has Node.js installed (for example, a container based on a Node.js image or one using nvm), you can use the Claude Code feature directly without adding the Node.js feature:

```json
"features": {
    "ghcr.io/anthropics/devcontainer-features/claude-code:1": {}
}
```
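
For example, a minimal sketch based on a Node.js image could look like this. The `node:20` image and the `postCreateCommand` check are assumptions for illustration; any image with `node` and `npm` on `PATH` should fit the same pattern.

```jsonc
{
    // Assumption: the official Node.js image, which already includes node and npm.
    "image": "node:20",
    "features": {
        // The Node.js feature is omitted because the image provides Node.js.
        "ghcr.io/anthropics/devcontainer-features/claude-code:1": {}
    },
    // Assumption: the CLI is installed on PATH as `claude`.
    "postCreateCommand": "claude --version"
}
```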

## Using with nvm

If your container has nvm pre-installed, you can add the Claude Code feature directly, and it will use the existing Node.js installation.
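
One way to check which Node.js installation nvm has selected is sketched below. It assumes a hypothetical `Dockerfile` next to `devcontainer.json` that installs nvm and a default Node.js version, provides `bash`, and sets `NVM_DIR` as an environment variable.

```jsonc
{
    // Assumption: hypothetical Dockerfile that installs nvm and sets NVM_DIR.
    "build": { "dockerfile": "Dockerfile" },
    "features": {
        "ghcr.io/anthropics/devcontainer-features/claude-code:1": {}
    },
    // Load nvm, then print the active Node.js version and the path to its binary.
    "postCreateCommand": [
        "bash",
        "-c",
        ". \"$NVM_DIR/nvm.sh\" && nvm current && command -v node"
    ]
}
```

The command sources `nvm.sh` explicitly because `nvm` is a shell function and non-interactive shells may not load it from a profile.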

