
# Claude Code CLI (claude-code)

Installs the Claude Code CLI globally.

## Example Usage

```json
"features": {
    "ghcr.io/anthropics/devcontainer-features/claude-code:1": {}
}
```

## Options

This feature lists no configurable options, so an empty object (`{}`) is all it needs.

| Options Id | Description | Type | Default Value |
|-----|-----|-----|-----|


## Customizations

### VS Code Extensions

- `anthropic.claude-code`
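
As a rough sketch of what this customization amounts to, the fragment below declares the same extension by hand using the standard `customizations.vscode.extensions` property. It assumes you open the container with VS Code, and `dbaeumer.vscode-eslint` is only an example of an extension you might add yourself.

```jsonc
"customizations": {
    "vscode": {
        "extensions": [
            // Listed above as this feature's extension; shown here for illustration
            "anthropic.claude-code",
            // Assumption: an unrelated example extension for your own project
            "dbaeumer.vscode-eslint"
        ]
    }
}
```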

# Using Claude Code in devcontainers

## Requirements

This feature requires Node.js and npm to be available in the container. Choose one of the following:

1. Use a base container image that includes Node.js.
2. Add the Node.js feature to your `devcontainer.json`.
3. Let this feature attempt to install Node.js automatically (best-effort; works on Debian/Ubuntu, Alpine, Fedora, RHEL, and CentOS).

Note: When this feature installs Node.js automatically, it uses a compatible LTS version (Node.js 18.x).
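
A minimal sketch of option 3 as a complete `devcontainer.json`. The container name, the Debian base image, and the post-create check are assumptions chosen for illustration; any supported distribution without Node.js should follow the same path.

```jsonc
{
    // Assumption: hypothetical container name
    "name": "claude-code-auto-node",
    // Assumption: a Debian image that does not ship with Node.js
    "image": "mcr.microsoft.com/devcontainers/base:debian",
    "features": {
        // No Node.js feature, so the best-effort automatic install applies
        "ghcr.io/anthropics/devcontainer-features/claude-code:1": {}
    },
    // Assumption: optional check that fails if node or npm is missing from PATH
    "postCreateCommand": "node --version && npm --version"
}
```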

## Recommended configuration

For most setups, we recommend explicitly adding both the Node.js feature and the Claude Code feature:

```json
"features": {
    "ghcr.io/devcontainers/features/node:1": {},
    "ghcr.io/anthropics/devcontainer-features/claude-code:1": {}
}
```
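
In a full `devcontainer.json`, this configuration might look like the sketch below. The container name, the Ubuntu base image, the Node.js version `20`, and the `claude --version` check are assumptions for illustration, not requirements of this feature.

```jsonc
{
    // Assumption: hypothetical container name
    "name": "claude-code-with-node",
    // Assumption: a general-purpose Ubuntu base image
    "image": "mcr.microsoft.com/devcontainers/base:ubuntu",
    "features": {
        "ghcr.io/devcontainers/features/node:1": {
            // Assumption: example version; pick the one your project needs
            "version": "20"
        },
        "ghcr.io/anthropics/devcontainer-features/claude-code:1": {}
    },
    // Assumption: the CLI is exposed on PATH as `claude`
    "postCreateCommand": "claude --version"
}
```

Adding the Node.js feature explicitly lets you choose the Node.js version instead of relying on the automatic install.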

## Using with containers that already have Node.js

If your container already has Node.js installed (for example, a container based on a Node.js image or one using nvm), you can use the Claude Code feature directly without adding the Node.js feature:

```json
"features": {
    "ghcr.io/anthropics/devcontainer-features/claude-code:1": {}
}
```
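
For example, a container based on a Node.js image could be configured as in this sketch. The container name and the `node:20` image tag are assumptions; any image with `node` and `npm` on `PATH` should work the same way.

```jsonc
{
    // Assumption: hypothetical container name
    "name": "claude-code-node-image",
    // Assumption: the official Node.js image, which already provides node and npm
    "image": "node:20",
    "features": {
        "ghcr.io/anthropics/devcontainer-features/claude-code:1": {}
    }
}
```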

## Using with nvm

If your container has nvm pre-installed, you can add the Claude Code feature on its own; it uses the existing Node.js installation.
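
A minimal sketch, assuming a hypothetical `Dockerfile` next to `devcontainer.json` that installs nvm plus a Node.js version and puts that version on `PATH`. The container name and the post-create check are also assumptions.

```jsonc
{
    // Assumption: hypothetical container name
    "name": "claude-code-nvm",
    "build": {
        // Assumption: hypothetical Dockerfile that installs nvm and Node.js
        "dockerfile": "Dockerfile"
    },
    "features": {
        "ghcr.io/anthropics/devcontainer-features/claude-code:1": {}
    },
    // Assumption: optional check that prints which node binary is found and its version
    "postCreateCommand": "command -v node && node --version"
}
```

If the printed path is not under your nvm directory, consider setting `PATH` with an `ENV` instruction in the Dockerfile.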



---

_Note: This file was auto-generated from the [devcontainer-feature.json](https://github.com/anthropics/devcontainer-features/blob/main/src/claude-code/devcontainer-feature.json). Add additional notes to a `NOTES.md`._
